# CLAUDE.md

## Commands

```bash
bun test                # Run tests
bun run typecheck       # TypeScript type checking
bun run format          # Format with prettier
bun run format:check    # Check formatting
```

## What This Is

A GitHub Action that lets Claude respond to `@claude` mentions on issues/PRs (tag mode) or run tasks given through the `prompt` input (agent mode). The mode is auto-detected: providing `prompt` selects agent mode; a comment or issue event containing `@claude` selects tag mode. See `src/modes/detector.ts`.
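
A minimal sketch of that rule, not the contents of `detector.ts`. `pickMode`, `TriggerInput`, and the event list are hypothetical; checking `prompt` first and returning `undefined` when nothing matches are assumptions.

```typescript
type Mode = "tag" | "agent";

// Hypothetical input shape; the real context type differs.
interface TriggerInput {
  prompt?: string; // the `prompt` action input
  eventName: string; // GitHub event name
  body: string; // comment or issue text
}

// Assumption: an illustrative subset of comment/issue events.
const TAG_EVENTS = new Set([
  "issues",
  "issue_comment",
  "pull_request_review_comment",
]);

// Hypothetical helper.
function pickMode(input: TriggerInput): Mode | undefined {
  // Assumption: an explicit prompt wins over a mention.
  if (input.prompt) return "agent";
  if (TAG_EVENTS.has(input.eventName) && input.body.includes("@claude")) {
    return "tag";
  }
  return undefined; // Assumption: no mode applies.
}
```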

## How It Runs

Single entrypoint: `src/entrypoints/run.ts` orchestrates everything, in this order:

1. Prepare (auth, permissions, trigger check, branch/comment creation).
2. Install the Claude Code CLI.
3. Execute Claude via `base-action/` functions (imported directly, not run as a subprocess).
4. Clean up (update the tracking comment, write the step summary).

SSH signing cleanup and token revocation are separate `always()` steps in `action.yml`.
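
The control flow looks roughly like this sketch. `runAction` and the `Phases` interface are hypothetical; only the phase order and the `prepareCompleted` flag come from this file.

```typescript
type FailedPhase = "prepare" | "execution";

// Hypothetical interface: one method per phase.
interface Phases {
  prepare(): Promise<void>;
  installCli(): Promise<void>;
  execute(): Promise<void>;
  cleanup(failure?: FailedPhase): Promise<void>;
}

// Hypothetical orchestrator.
async function runAction(phases: Phases): Promise<void> {
  let prepareCompleted = false;
  let failure: FailedPhase | undefined;
  try {
    await phases.prepare();
    prepareCompleted = true;
    await phases.installCli();
    await phases.execute();
  } catch {
    // Anything thrown after prepare finished counts as an execution failure.
    failure = prepareCompleted ? "execution" : "prepare";
  }
  // The tracking comment shows a different message for each failed phase.
  await phases.cleanup(failure);
}
```

Cleanup code in `run.ts` won't run if the process crashes, which is why token revocation lives outside `run.ts`.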

`base-action/` is also published standalone as `@anthropic-ai/claude-code-base-action`. Don't break its public API. It reads config from `INPUT_`-prefixed env vars (set by `action.yml`), not from action inputs directly.

## Key Concepts

**Auth priority**: the user-provided `github_token` input takes precedence over the GitHub App OIDC token (the default). `claude_code_oauth_token` and `anthropic_api_key` authenticate to the Claude API, not GitHub. Token setup lives in `src/github/token.ts`.
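
A minimal sketch of that precedence. `resolveGitHubToken` and `fetchAppToken` are hypothetical names, and skipping the OIDC request when a user token exists is an assumption.

```typescript
// Hypothetical helper; see src/github/token.ts for the real setup.
async function resolveGitHubToken(
  userToken: string | undefined, // the `github_token` input
  fetchAppToken: () => Promise<string>, // hypothetical OIDC-based fetch
): Promise<string> {
  // Assumption: a user token short-circuits the OIDC path entirely.
  if (userToken) return userToken;
  return fetchAppToken();
}
```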

**Mode lifecycle**: `detectMode()` in `src/modes/detector.ts` picks the mode name ("tag" or "agent"). Trigger checking and prepare dispatch are inlined in `run.ts`: tag mode calls `prepareTagMode()` from `src/modes/tag/`, agent mode calls `prepareAgentMode()` from `src/modes/agent/`.
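
The inlined dispatch can be sketched as follows. The two `prepare*` functions here are stubs with assumed signatures, and `dispatchPrepare` and its `triggered` flag are hypothetical.

```typescript
type Mode = "tag" | "agent";

// Stubs: the real functions take arguments and return richer results.
const prepareTagMode = async (): Promise<string> => "tag prepared";
const prepareAgentMode = async (): Promise<string> => "agent prepared";

// Hypothetical helper standing in for the logic inlined in run.ts.
async function dispatchPrepare(
  mode: Mode,
  triggered: boolean,
): Promise<string | undefined> {
  // Assumption: a failed trigger check skips prepare.
  if (!triggered) return undefined;
  switch (mode) {
    case "tag":
      return prepareTagMode();
    case "agent":
      return prepareAgentMode();
    default: {
      // Typecheck fails here if a new mode is added without a case.
      const unhandled: never = mode;
      throw new Error(`Unhandled mode: ${unhandled}`);
    }
  }
}
```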

**Prompt construction**: Tag mode's `prepareTagMode()` builds the prompt by fetching GitHub data (`src/github/data/fetcher.ts`), formatting it as markdown (`src/github/data/formatter.ts`), and writing it to a temp file via `createPrompt()`. That prompt includes the issue/PR body, comments, diff, and CI status. Agent mode writes the user's prompt directly. This is the most important part of the action, because the prompt is what Claude sees.
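
A sketch of how the two modes differ, leaving out the fetch and the temp-file write. All names, the data shape, and the section headings are hypothetical; `formatter.ts` defines the real layout.

```typescript
// Hypothetical shape for already-fetched GitHub data.
interface FetchedData {
  body: string;
  comments: string[];
  diff: string;
  ciStatus: string;
}

type PromptSource =
  | { mode: "tag"; data: FetchedData }
  | { mode: "agent"; prompt: string };

// Hypothetical formatter: one markdown section per kind of data.
function formatAsMarkdown(data: FetchedData): string {
  const comments = data.comments.map((c) => `- ${c}`).join("\n");
  return [
    `## Body\n\n${data.body}`,
    `## Comments\n\n${comments}`,
    `## Diff\n\n${data.diff}`,
    `## CI status\n\n${data.ciStatus}`,
  ].join("\n\n");
}

// Hypothetical helper: agent mode passes the user's prompt through unchanged.
function buildPrompt(source: PromptSource): string {
  return source.mode === "agent"
    ? source.prompt
    : formatAsMarkdown(source.data);
}
```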

## Things That Will Bite You

- **Strict TypeScript**: `noUnusedLocals` and `noUnusedParameters` are enabled. Typecheck fails on unused locals and parameters.
- **Discriminated unions for GitHub context**: `GitHubContext` is a union type, so call `isEntityContext(context)` before accessing entity-specific fields like `context.issue` or `context.pullRequest`.
- **Token lifecycle matters**: The GitHub App token is obtained early and revoked in a separate `always()` step in `action.yml`. If you move token revocation into `run.ts`, it won't run if the process crashes. The same applies to SSH signing cleanup.
- **Error phase attribution**: The catch block in `run.ts` uses `prepareCompleted` to distinguish prepare failures from execution failures. The tracking comment shows different messages for each.
- **`action.yml` outputs reference step IDs**: Outputs like `execution_file`, `branch_name`, and `github_token` reference `steps.run.outputs.*`. If you rename the step ID, update the outputs section too.
- **Integration testing** happens in a separate repo (`install-test`), not here. The tests in this repo are unit tests.

## Code Conventions

- Runtime is Bun, not Node. Use `bun test`, not `jest`.
- `moduleResolution` is `"bundler"`, so imports don't need `.js` extensions.
- GitHub API calls should use retry logic (`src/utils/retry.ts`).
- MCP servers are auto-installed at runtime to `~/.claude/mcp/github-{type}-server/`.
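
For the retry convention, this sketch shows the general shape using exponential backoff. `withRetry`, its parameters, its defaults, and the backoff strategy are assumptions; call the helper in `src/utils/retry.ts` rather than copying this.

```typescript
// Hypothetical helper; not the API of src/utils/retry.ts.
async function withRetry<T>(
  operation: () => Promise<T>,
  maxAttempts = 3, // Assumption: illustrative default.
  baseDelayMs = 1000, // Assumption: illustrative default.
): Promise<T> {
  for (let attempt = 1; ; attempt++) {
    try {
      return await operation();
    } catch (error) {
      // Out of attempts: surface the last error.
      if (attempt >= maxAttempts) throw error;
      // Double the wait after each failure.
      const delayMs = baseDelayMs * 2 ** (attempt - 1);
      await new Promise((resolve) => setTimeout(resolve, delayMs));
    }
  }
}
```

Pass a function, not a promise, so each attempt issues a fresh API call.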

## Security hardening for GitHub Actions

Workflow jobs in this repository that call Claude run with three protections. Keep them when you add or edit a workflow.

1. **Egress-firewall runner.** The job has `runs-on: ubuntu-24.04-firewall`, a GitHub-hosted runner that filters the job's outbound network traffic. Do not move a job that calls Claude to another runner.
2. **Network allow list.** `.github/egress-firewall.yaml` lists the hosts those jobs may reach, besides any that GitHub's firewall allows by default. Keep `mode: enforce`, which is what makes the firewall block the rest. Follow that file's header when you add a host.
3. **Auto permission mode.** Every step that runs the Claude Code action (`uses: anthropics/claude-code-action`, or this repository's own `./` and `./base-action`) passes `--permission-mode auto` in `claude_args`. In that mode, a tool call that needs permission and is not covered by the allowed tools runs only if Claude Code's safety review passes it. Allow only the tools the job needs, and keep any `--disallowedTools` list a step has. Use `claude-opus-4-6` or a newer model: on an older one, Claude Code falls back to its default permission mode.
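
A simplified mental model of protection 3, not Claude Code's implementation. Every name is hypothetical, tools are matched by exact name, and checking the disallowed list first is an assumption.

```typescript
// Hypothetical shape for a single tool call.
interface ToolCall {
  tool: string;
  needsPermission: boolean;
}

// Hypothetical helper: does this call run under auto mode?
function runsInAutoMode(
  call: ToolCall,
  allowed: Set<string>,
  disallowed: Set<string>,
  safetyReviewPasses: (call: ToolCall) => boolean,
): boolean {
  // Assumption: a disallowed tool is blocked before anything else.
  if (disallowed.has(call.tool)) return false;
  // These calls skip the review.
  if (!call.needsPermission || allowed.has(call.tool)) return true;
  // Everything else depends on the review.
  return safetyReviewPasses(call);
}
```

In this model an allowed tool bypasses the review, which is the reason to allow only what the job needs.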

The action starts sessions in auto mode by default (`src/modes/permission-mode.ts`), except when any of these is set:

- `allowed_non_write_users`
- `allowed_bots`
- a custom `ANTHROPIC_BASE_URL`
- `path_to_claude_code_executable`
- a `settings` input that sets a base URL, sets another mode, or is a file path

Workflows here still pass the flag explicitly, so that the check below can see it and a change to the default can't weaken them.
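
A sketch of those exceptions, not the code in `permission-mode.ts`. The helper and field names are hypothetical; the settings keys (`env.ANTHROPIC_BASE_URL`, `permissions.defaultMode`) and treating any non-JSON value as a file path are assumptions.

```typescript
// Hypothetical view of the relevant inputs.
interface AutoModeInputs {
  allowedNonWriteUsers?: string;
  allowedBots?: string;
  customBaseUrl?: string;
  executablePath?: string;
  settings?: string; // inline JSON or a file path
}

// Assumption: settings keys for the base URL and the permission mode.
interface Settings {
  env?: { ANTHROPIC_BASE_URL?: string };
  permissions?: { defaultMode?: string };
}

function settingsAllowAuto(settings: string): boolean {
  let parsed: unknown;
  try {
    parsed = JSON.parse(settings);
  } catch {
    return false; // Assumption: not JSON, so treat it as a file path.
  }
  if (typeof parsed !== "object" || parsed === null) return false;
  const { env, permissions } = parsed as Settings;
  if (env?.ANTHROPIC_BASE_URL) return false;
  const mode = permissions?.defaultMode;
  return mode === undefined || mode === "auto";
}

// Hypothetical helper: true when no exception applies.
function defaultsToAutoMode(inputs: AutoModeInputs): boolean {
  if (
    inputs.allowedNonWriteUsers ||
    inputs.allowedBots ||
    inputs.customBaseUrl ||
    inputs.executablePath
  ) {
    return false;
  }
  return inputs.settings ? settingsAllowAuto(inputs.settings) : true;
}
```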

`.github/workflows/workflow-hardening.yml` fails when:

- a job that runs the Claude Code action or mentions `ANTHROPIC_FEDERATION_RULE_ID` breaks protection 1 or 3, or
- the allow list is missing, empty, not `mode: enforce`, or names a host with `*`.

It cannot see a job that calls Claude another way, so check new workflows by hand too. If a job cannot meet protection 1 or 3, add it with the reason to the matching exemption table in `.github/scripts/check_workflow_hardening.py`. A job in `EXEMPT_FROM_AUTO_MODE` must set no permission mode at all. Do not skip or weaken the check.
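
The rules can be sketched over already-parsed data. This is an illustration in TypeScript, not a port of the Python script; the `Job` and `AllowList` shapes, function names, messages, and flag regexes are all assumptions.

```typescript
// Hypothetical parsed forms of the YAML files.
interface AllowList {
  mode: string;
  hosts: string[];
}
interface Job {
  name: string;
  runsOn: string;
  claudeArgs: string[]; // one entry per step that runs the action
  mentionsFederationRule: boolean;
}

function allowListProblems(list: AllowList | undefined): string[] {
  if (!list) return ["allow list missing"];
  const problems: string[] = [];
  if (list.hosts.length === 0) problems.push("allow list empty");
  if (list.mode !== "enforce") problems.push("mode is not enforce");
  if (list.hosts.some((h) => h.includes("*"))) problems.push("wildcard host");
  return problems;
}

function jobProblems(
  job: Job,
  exemptFromRunner: Set<string>, // hypothetical name for the protection 1 table
  exemptFromAutoMode: Set<string>,
): string[] {
  // Jobs that call Claude some other way are invisible to the check.
  if (job.claudeArgs.length === 0 && !job.mentionsFederationRule) return [];
  const problems: string[] = [];
  if (
    !exemptFromRunner.has(job.name) &&
    job.runsOn !== "ubuntu-24.04-firewall"
  ) {
    problems.push("wrong runner");
  }
  for (const args of job.claudeArgs) {
    if (exemptFromAutoMode.has(job.name)) {
      // Exempt jobs must not set any permission mode.
      if (/--permission-mode\b/.test(args)) problems.push("exempt job sets mode");
    } else if (!/--permission-mode[ =]auto\b/.test(args)) {
      problems.push("missing auto mode");
    }
  }
  return problems;
}
```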

Keep each workflow's `permissions:` block minimal, and never print tokens or environment variables in workflow logs.
