# Contributor Covenant Code of Conduct

## Our Pledge

We as members, contributors, and leaders pledge to make participation in our
community a harassment-free experience for everyone, regardless of age, body
size, visible or invisible disability, ethnicity, sex characteristics, gender
identity and expression, level of experience, education, socio-economic status,
nationality, personal appearance, race, religion, or sexual identity
and orientation.

We pledge to act and interact in ways that contribute to an open, welcoming,
diverse, inclusive, and healthy community.

## Our Standards

Examples of behavior that contributes to a positive environment for our
community include:

- Demonstrating empathy and kindness toward other people
- Being respectful of differing opinions, viewpoints, and experiences
- Giving and gracefully accepting constructive feedback
- Accepting responsibility and apologizing to those affected by our mistakes,
  and learning from the experience
- Focusing on what is best not just for us as individuals, but for the
  overall community

Examples of unacceptable behavior include:

- The use of sexualized language or imagery, and sexual attention or
  advances of any kind
- Trolling, insulting or derogatory comments, and personal or political attacks
- Public or private harassment
- Publishing others' private information, such as a physical or email
  address, without their explicit permission
- Other conduct which could reasonably be considered inappropriate in a
  professional setting

## Enforcement Responsibilities

Community leaders are responsible for clarifying and enforcing our standards of
acceptable behavior and will take appropriate and fair corrective action in
response to any behavior that they deem inappropriate, threatening, offensive,
or harmful.

Community leaders have the right and responsibility to remove, edit, or reject
comments, commits, code, wiki edits, issues, and other contributions that are
not aligned to this Code of Conduct, and will communicate reasons for moderation
decisions when appropriate.

## Scope

This Code of Conduct applies within all community spaces, and also applies when
an individual is officially representing the community in public spaces.
Examples of representing our community include using an official e-mail address,
posting via an official social media account, or acting as an appointed
representative at an online or offline event.

## Enforcement

Instances of abusive, harassing, or otherwise unacceptable behavior may be
reported to the community leaders responsible for enforcement at
claude-code-action-coc@anthropic.com.
All complaints will be reviewed and investigated promptly and fairly.

All community leaders are obligated to respect the privacy and security of the
reporter of any incident.

## Enforcement Guidelines

Community leaders will follow these Community Impact Guidelines in determining
the consequences for any action they deem in violation of this Code of Conduct:

### 1. Correction

**Community Impact**: Use of inappropriate language or other behavior deemed
unprofessional or unwelcome in the community.

**Consequence**: A private, written warning from community leaders, providing
clarity around the nature of the violation and an explanation of why the
behavior was inappropriate. A public apology may be requested.

### 2. Warning

**Community Impact**: A violation through a single incident or series
of actions.

**Consequence**: A warning with consequences for continued behavior. No
interaction with the people involved, including unsolicited interaction with
those enforcing the Code of Conduct, for a specified period of time. This
includes avoiding interactions in community spaces as well as external channels
like social media. Violating these terms may lead to a temporary or
permanent ban.

### 3. Temporary Ban

**Community Impact**: A serious violation of community standards, including
sustained inappropriate behavior.

**Consequence**: A temporary ban from any sort of interaction or public
communication with the community for a specified period of time. No public or
private interaction with the people involved, including unsolicited interaction
with those enforcing the Code of Conduct, is allowed during this period.
Violating these terms may lead to a permanent ban.

### 4. Permanent Ban

**Community Impact**: Demonstrating a pattern of violation of community
standards, including sustained inappropriate behavior, harassment of an
individual, or aggression toward or disparagement of classes of individuals.

**Consequence**: A permanent ban from any sort of public interaction within
the community.

## Attribution

This Code of Conduct is adapted from the [Contributor Covenant][homepage],
version 2.0, available at
https://www.contributor-covenant.org/version/2/0/code_of_conduct.html.

Community Impact Guidelines were inspired by [Mozilla's code of conduct
enforcement ladder](https://github.com/mozilla/diversity).

For answers to common questions about this code of conduct, see the FAQ at
https://www.contributor-covenant.org/faq. Translations are available at
https://www.contributor-covenant.org/translations.

[homepage]: https://www.contributor-covenant.org
