# Contributing to Claude Code Action

Thank you for your interest in contributing to Claude Code Action! This document provides guidelines and instructions for contributing to the project.

## Getting Started

### Prerequisites

- [Bun](https://bun.sh/) runtime
- [Docker](https://www.docker.com/) (for running GitHub Actions locally)
- [act](https://github.com/nektos/act) (installed automatically by our test script)
- An Anthropic API key (for testing)

### Setup

1. Fork the repository on GitHub and clone your fork:

   ```bash
   git clone https://github.com/your-username/claude-code-action.git
   cd claude-code-action
   ```

2. Install dependencies:

   ```bash
   bun install
   ```

3. Set up your Anthropic API key:

   ```bash
   export ANTHROPIC_API_KEY="your-api-key-here"
   ```
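
To confirm the setup is complete, a minimal sketch like the following can check that the tools are on your `PATH` and that the key is exported. The `check_prereqs` function is a hypothetical helper, not a script in this repository.

```bash
# Hypothetical helper: reports every missing prerequisite, then returns
# 0 if nothing is missing and 1 otherwise.
check_prereqs() {
  local missing=0 tool
  for tool in "$@"; do
    # command -v succeeds only if the shell can find the command
    if ! command -v "$tool" >/dev/null 2>&1; then
      echo "missing tool: $tool" >&2
      missing=1
    fi
  done
  # Test that the key is non-empty without printing it
  if [ -z "${ANTHROPIC_API_KEY:-}" ]; then
    echo "ANTHROPIC_API_KEY is not set" >&2
    missing=1
  fi
  return "$missing"
}
```

Call it as `check_prereqs bun docker act`. It checks only that the key is non-empty, not that it is valid.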

## Development

### Available Scripts

- `bun test` - Run all tests
- `bun run typecheck` - Type check the code
- `bun run format` - Format code with Prettier
- `bun run format:check` - Check code formatting
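
The two formatting scripts can be combined so that files are rewritten only when needed. This sketch assumes `format:check` exits non-zero when a file is not formatted; `fix_format` is a hypothetical name.

```bash
# Hypothetical helper: reformat only when the check fails.
fix_format() {
  # Assumption: format:check exits non-zero on unformatted files
  if bun run format:check; then
    return 0
  fi
  # Rewrite the files, then summarize what changed in the working tree
  bun run format && git diff --stat
}
```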

## Testing

### Running Tests Locally

1. **Unit Tests**:

   ```bash
   bun test
   ```
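
While iterating on one area, it can be quicker to run a subset of the tests. A minimal sketch, using Bun's path filter and its `--test-name-pattern` option; the `run_tests_matching` wrapper is hypothetical.

```bash
# Hypothetical wrapper around bun test.
# $1: filter matched against test file paths
# $2: pattern matched against test names
run_tests_matching() {
  bun test --test-name-pattern "$2" "$1"
}
```

For example, `run_tests_matching parser "empty input"` would target tests named like "empty input" in files whose path contains `parser` (both values are placeholders). Run the full suite before opening a pull request.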

## Pull Request Process

1. Create a new branch from `main`:

   ```bash
   git checkout -b feature/your-feature-name
   ```

2. Make your changes and commit them:

   ```bash
   git add .
   git commit -m "feat: add new feature"
   ```

3. Run the tests, type check, and format check:

   ```bash
   bun test
   bun run typecheck
   bun run format:check
   ```

4. Push your branch, then open a pull request on GitHub:

   ```bash
   git push origin feature/your-feature-name
   ```

5. Ensure all CI checks pass. On a pull request from a fork, checks usually start only after a maintainer approves them, and jobs that call Claude are skipped.

6. Request a review from the maintainers.
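
Steps 3 and 4 can be chained so that nothing is pushed unless the local checks pass. This is a sketch, assuming the GitHub CLI (`gh`) is installed and authenticated and that `origin` points at your fork; `submit_pr` is a hypothetical name.

```bash
# Hypothetical helper: run the checks, push, and open a pull request.
submit_pr() {
  local branch
  branch=$(git rev-parse --abbrev-ref HEAD) || return 1
  if [ "$branch" = "main" ]; then
    echo "create a feature branch first" >&2
    return 1
  fi
  # Each command runs only if the previous one succeeded
  bun test &&
    bun run typecheck &&
    bun run format:check &&
    git push -u origin "$branch" &&
    gh pr create --base main --fill # assumption: gh is installed and logged in
}
```

The `--fill` flag takes the title and body from your commits, so review them on GitHub afterwards.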

### Breaking Changes

Add the `breaking-change` label if a workflow that works today could fail or behave differently after upgrading, even though the workflow itself has not changed. Workflows on `@v1` pick up each release immediately, so this label is the only warning they get.

Labeled pull requests get their own section in the release notes, and the release title includes `(breaking changes)`. The notes show only the pull request's title, so make sure the title states what changes.
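
One way to set the label and the title together is through the GitHub CLI (`gh`). A minimal sketch, assuming `gh` is authenticated and your account is allowed to apply labels; `mark_breaking` is a hypothetical name.

```bash
# Hypothetical helper.
# $1: pull request number
# $2: title that states what changes (it appears in the release notes)
mark_breaking() {
  # Assumption: the account has permission to apply labels
  gh pr edit "$1" --add-label breaking-change --title "$2"
}
```

If you can't apply labels yourself, ask a maintainer to add it.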

### For Maintainers: Pull Requests from Outside Contributors

These steps are for pull requests from forks whose author does not have write access.

1. Review the changes, including any to workflow files and test scripts.
2. Select **Approve and run**, which starts every waiting workflow. `ci.yml` runs the tests, type check, and format check. GitHub gives these runs a read-only token and no secrets. New commits may need another approval.
3. Check the result. Jobs that call Claude, such as `claude-review.yml` and the ones in `test-*.yml`, show as skipped, which doesn't mean they passed. The `test-*.yml` jobs run on `main` after the merge.
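
For step 1, it can help to list the changed files that most deserve a close read before approving. A rough sketch: `flag_sensitive_paths` is a hypothetical helper, and the path patterns are assumptions to adjust to the repository layout.

```bash
# Hypothetical filter: reads file paths on stdin and prints those that look
# like workflow files, tests, or shell scripts (patterns are assumptions).
flag_sensitive_paths() {
  # grep exits 1 when nothing matches, which is not an error here
  grep -E '^\.github/workflows/|(^|/)test/|\.test\.ts$|\.sh$' || true
}
```

With the GitHub CLI, this could be used as `gh pr diff <pr-number> --name-only | flag_sensitive_paths`. It narrows where to look first and does not replace reviewing the whole diff.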

Mentioning `@claude` on a pull request from a fork does nothing in this repository: `claude.yml` skips its Claude job. Don't work around that by pushing the fork's commits to a branch here, because Claude then trusts them as yours. See [Running code from pull requests](./docs/security.md#running-code-from-pull-requests).

## Action Development

### Testing Your Changes

When modifying the action, test it in a real GitHub Actions workflow:

1. Create a test repository.
2. In a workflow there, use your branch as the action source:

   ```yaml
   uses: your-username/claude-code-action@your-branch
   ```
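
A complete test workflow needs more than the `uses:` line. This sketch prints a minimal, manually triggered one. The `print_test_workflow` name is hypothetical, and the input names (`anthropic_api_key`, `prompt`), the permissions, the checkout version, and the `ANTHROPIC_API_KEY` repository secret are assumptions to check against the action's own metadata and docs.

```bash
# Hypothetical helper: prints a workflow that runs the action from $1.
# Assumptions: input names, permissions, checkout version, and secret name.
print_test_workflow() {
  # The backslash keeps the shell from expanding the secrets expression
  cat <<EOF
name: Test action branch
on: workflow_dispatch
jobs:
  claude:
    runs-on: ubuntu-latest
    permissions:
      contents: read
      id-token: write
    steps:
      - uses: actions/checkout@v4
      - uses: $1
        with:
          anthropic_api_key: \${{ secrets.ANTHROPIC_API_KEY }}
          prompt: Summarize this repository.
EOF
}
```

In the test repository, save the output of `print_test_workflow your-username/claude-code-action@your-branch` to a file under `.github/workflows/`, commit it to the default branch, and start it from the Actions tab.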

### Debugging

- Use `console.log` for debugging during development
- Check the GitHub Actions logs for runtime issues
- Run `act` with the `-v` flag for verbose output:
  ```bash
  act push -v --secret ANTHROPIC_API_KEY="$ANTHROPIC_API_KEY"
  ```
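
Verbose output from every job can be hard to read, so it may help to run one job at a time. A minimal sketch, assuming `ANTHROPIC_API_KEY` is already exported; `act_job` is a hypothetical wrapper.

```bash
# Hypothetical wrapper: runs a single job for the push event, verbosely.
# $1: job ID, as listed by `act -l`
act_job() {
  # With no value given, act reads the secret from the environment variable
  # of the same name (assumption: it is exported in this shell)
  act push -v -j "$1" -s ANTHROPIC_API_KEY
}
```

Passing only the secret's name keeps the key's value out of the command-line arguments.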

## Common Issues

### Docker Issues

Make sure Docker is running before using `act`. The following command lists running containers, and fails if it can't reach the Docker daemon:

```bash
docker ps
```
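
If Docker was only just started, the daemon may need a few seconds before it answers. A small sketch that polls `docker ps` until it succeeds; the `wait_for_docker` name and the default of 30 attempts are assumptions.

```bash
# Hypothetical helper: polls the Docker daemon once per second.
# $1: number of attempts (assumed default: 30)
wait_for_docker() {
  local tries=${1:-30}
  while [ "$tries" -gt 0 ]; do
    if docker ps >/dev/null 2>&1; then
      return 0
    fi
    tries=$((tries - 1))
    sleep 1
  done
  echo "Docker is not responding" >&2
  return 1
}
```

For example, `wait_for_docker && act push` starts `act` only once Docker responds.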
