![Claude Code Action responding to a comment](https://github.com/user-attachments/assets/1d60c2e9-82ed-4ee5-b749-f9e021c85f4d)

# Claude Code Action

A general-purpose [Claude Code](https://claude.ai/code) action for GitHub PRs and issues that can answer questions and implement code changes. The action detects when to activate from your workflow context: it can respond to @claude mentions, react to issue assignments, or run automation tasks with explicit prompts. It supports multiple authentication methods, including the direct Anthropic API (API key or workload identity federation), Amazon Bedrock, Google Vertex AI, and Microsoft Foundry.
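
As a rough sketch of how the workflow context drives activation, the two step fragments here differ only in whether `prompt` is set. The `anthropics/claude-code-action@v1` reference, the `anthropic_api_key` input, and the `ANTHROPIC_API_KEY` secret name are assumptions; check them against the [Usage Guide](./docs/usage.md).

```yaml
# Interactive use: no `prompt`, so the step is expected to wait for a
# trigger such as an @claude mention in a comment.
- uses: anthropics/claude-code-action@v1 # assumed action reference
  with:
    anthropic_api_key: ${{ secrets.ANTHROPIC_API_KEY }} # assumed input and secret names

# Automation use: an explicit `prompt` tells Claude what to do when the job runs.
- uses: anthropics/claude-code-action@v1 # assumed action reference
  with:
    anthropic_api_key: ${{ secrets.ANTHROPIC_API_KEY }} # assumed input and secret names
    prompt: "Summarize the open TODO comments in this repository" # hypothetical task
```

You would normally put only one of these steps in a given job.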

## Features

- 🎯 **Intelligent Mode Detection**: Selects the execution mode from your workflow context, with no mode configuration needed
- 🤖 **Interactive Code Assistant**: Claude can answer questions about code, architecture, and programming
- 🔍 **Code Review**: Analyzes PR changes and suggests improvements
- ✨ **Code Implementation**: Can implement simple fixes, refactoring, and even new features
- 💬 **PR/Issue Integration**: Works through GitHub comments and PR reviews
- 🛠️ **Flexible Tool Access**: Uses GitHub APIs and file operations (additional tools can be enabled via configuration)
- 📋 **Progress Tracking**: Shows checkboxes that update as Claude completes each task
- 📊 **Structured Outputs**: Get validated JSON results that automatically become GitHub Action outputs for complex automations
- 🏃 **Runs on Your Infrastructure**: The action executes entirely on your own GitHub runner (model API calls go to your chosen provider)
- ⚙️ **Simplified Configuration**: Unified `prompt` and `claude_args` inputs keep configuration aligned with the Claude Code SDK
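
To show how `prompt`, `claude_args`, and structured outputs could fit together, here is a minimal sketch that asks Claude for a JSON verdict and branches on it in a later step. The action reference, the `anthropic_api_key` input, the `--json-schema` flag, the `structured_output` output name, and the permissions are assumptions, and the schema fields are hypothetical; confirm them in the [Usage Guide](./docs/usage.md).

```yaml
name: README check
on: workflow_dispatch # run manually from the Actions tab

jobs:
  check:
    runs-on: ubuntu-latest
    permissions:
      contents: read
      id-token: write # assumed to be needed for GitHub app authentication
    steps:
      - uses: actions/checkout@v4

      - id: analyze
        uses: anthropics/claude-code-action@v1 # assumed action reference
        with:
          anthropic_api_key: ${{ secrets.ANTHROPIC_API_KEY }} # assumed names
          prompt: "Check whether README.md explains how to install the project."
          # Assumed flag; `has_install_docs` and `reason` are hypothetical fields.
          claude_args: |
            --json-schema '{"type":"object","properties":{"has_install_docs":{"type":"boolean"},"reason":{"type":"string"}},"required":["has_install_docs","reason"]}'

      # Runs only when Claude reports that install docs are missing.
      # `structured_output` is an assumed output name.
      - if: fromJSON(steps.analyze.outputs.structured_output).has_install_docs == false
        env:
          REASON: ${{ fromJSON(steps.analyze.outputs.structured_output).reason }}
        run: |
          echo "Install docs missing: $REASON"
```

Passing the model's text through `env` rather than interpolating it into `run` keeps it from being interpreted as shell code.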

## 📦 Upgrading from v0.x?

**See our [Migration Guide](./docs/migration-guide.md)** for step-by-step instructions on updating your workflows to v1.0. The new version simplifies configuration while maintaining compatibility with most existing setups.
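
As a rough illustration of the kind of change involved, this sketch moves a v0.x step onto the unified `prompt` and `claude_args` inputs. The `@beta` and `@v1` references, the old `direct_prompt` and `max_turns` inputs, the `--max-turns` flag, and the API key names are assumptions; treat the Migration Guide as the source of truth for the exact mapping.

```yaml
# Before (v0.x, assumed input names): one dedicated input per setting
- uses: anthropics/claude-code-action@beta
  with:
    anthropic_api_key: ${{ secrets.ANTHROPIC_API_KEY }}
    direct_prompt: "Review this PR for bugs" # hypothetical task
    max_turns: "5"

# After (v1.0, assumed flag name): the task goes in `prompt`,
# and CLI-style options go in `claude_args`
- uses: anthropics/claude-code-action@v1
  with:
    anthropic_api_key: ${{ secrets.ANTHROPIC_API_KEY }}
    prompt: "Review this PR for bugs" # hypothetical task
    claude_args: "--max-turns 5"
```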

## Quickstart

The easiest way to set up this action is through [Claude Code](https://claude.ai/code) in the terminal: start `claude` and run `/install-github-app`.

The command guides you through installing the GitHub app and adding the required secrets.

**Note**:

- You must be a repository admin to install the GitHub app and add secrets.
- This quickstart method is only available to direct Anthropic API users. For Amazon Bedrock, Google Vertex AI, or Microsoft Foundry setup, see [docs/cloud-providers.md](./docs/cloud-providers.md).
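
Once the app and secrets are in place, a workflow that answers @claude mentions might look like this minimal sketch. The file name is hypothetical, and the workflow produced by `/install-github-app` may differ; see the [Setup Guide](./docs/setup.md) for details.

```yaml
# .github/workflows/claude.yml (hypothetical file name)
name: Claude
on:
  issue_comment: # comments on issues and on PR conversations
    types: [created]
  pull_request_review_comment: # inline comments on PR diffs
    types: [created]

jobs:
  claude:
    # Skip the job entirely unless the comment mentions @claude.
    if: contains(github.event.comment.body, '@claude')
    runs-on: ubuntu-latest
    permissions:
      contents: write # push code changes
      pull-requests: write # reply on PRs
      issues: write # reply on issues
      id-token: write # required for the default GitHub App authentication
    steps:
      - uses: actions/checkout@v6
      - uses: anthropics/claude-code-action@v1
        with:
          anthropic_api_key: ${{ secrets.ANTHROPIC_API_KEY }}
```

After merging it to the default branch, you could try it with a comment such as `@claude what does this function do?` on an issue or PR.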

## 📚 Solutions & Use Cases

Looking for a specific automation pattern? Our **[Solutions Guide](./docs/solutions.md)** covers:

- **🔍 Automatic PR Code Review** - Full review automation
- **📂 Path-Specific Reviews** - Trigger on critical file changes
- **👥 External Contributor Reviews** - Special handling for new contributors
- **📝 Custom Review Checklists** - Enforce team standards
- **🔄 Scheduled Maintenance** - Automated repository health checks
- **🏷️ Issue Triage & Labeling** - Automatic categorization
- **📖 Documentation Sync** - Keep docs updated with code changes
- **🔒 Security-Focused Reviews** - OWASP-aligned security analysis
- **📊 DIY Progress Tracking** - Create tracking comments in automation mode

Each solution includes a complete working example, configuration details, and expected outcomes.
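
To give a feel for these patterns, here is a minimal sketch of a path-specific, security-focused review; it is not the Solutions Guide's own version. The `src/auth/**` path is hypothetical.

```yaml
name: Auth review
on:
  pull_request:
    types: [opened, synchronize]
    paths:
      - "src/auth/**" # hypothetical critical path; only matching PRs trigger the job

jobs:
  review:
    runs-on: ubuntu-latest
    permissions:
      contents: read
      pull-requests: write # post the review comment
      id-token: write # required for the default GitHub App authentication
    steps:
      - uses: actions/checkout@v6
      - uses: anthropics/claude-code-action@v1
        with:
          anthropic_api_key: ${{ secrets.ANTHROPIC_API_KEY }}
          prompt: |
            REPO: ${{ github.repository }}
            PR NUMBER: ${{ github.event.pull_request.number }}

            Review the changes under src/auth/ for security issues such as
            injection and broken access control. Post your findings as a
            single comment using `gh pr comment`.
          # Allow reading the diff and posting a comment via gh.
          claude_args: |
            --allowedTools "Bash(gh pr diff:*),Bash(gh pr comment:*)"
```

Filtering with `paths` at the workflow level means the job never starts for unrelated PRs, so they use no runner time or API calls.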

## Documentation

- **[Solutions Guide](./docs/solutions.md)** - **🎯 Ready-to-use automation patterns**
- **[Migration Guide](./docs/migration-guide.md)** - **⭐ Upgrading from v0.x to v1.0**
- [Setup Guide](./docs/setup.md) - Manual setup, custom GitHub apps, and security best practices
- [Usage Guide](./docs/usage.md) - Basic usage, workflow configuration, and input parameters
- [Custom Automations](./docs/custom-automations.md) - Examples of automated workflows and custom prompts
- [Configuration](./docs/configuration.md) - MCP servers, permissions, environment variables, and advanced settings
- [Experimental Features](./docs/experimental.md) - Execution modes and network restrictions
- [Cloud Providers](./docs/cloud-providers.md) - Amazon Bedrock, Google Vertex AI, and Microsoft Foundry setup
- [Capabilities & Limitations](./docs/capabilities-and-limitations.md) - What Claude can and cannot do
- [Security](./docs/security.md) - Access control, permissions, and commit signing
- [FAQ](./docs/faq.md) - Common questions and troubleshooting

## 📚 FAQ

Having issues or questions? Check out our [Frequently Asked Questions](./docs/faq.md) for solutions to common problems and detailed explanations of Claude's capabilities and limitations.

## License

This project is licensed under the MIT License. See the LICENSE file for details.
