# Claude Code GitHub Action Roadmap

Thank you for trying out the beta of our GitHub Action! This document outlines our path to `v1.0`. Items are not necessarily in priority order.

## Path to 1.0

- ~**Ability to see GitHub Action CI results** - Let Claude inspect CI failures and update PRs to fix failing tests, lint errors, and similar issues.~
- **Cross-repo support** - Enable Claude to work across multiple repositories in a single session.
- **Ability to modify workflow files** - Let Claude update GitHub Actions workflows and other CI configuration files.
- **Support for `workflow_dispatch` and `repository_dispatch` events** - Run Claude on events that other workflows or external services trigger through the API.
- **Ability to disable commit signing** - Add an option to turn off GPG signing in environments that don't require it, so Claude can commit with normal `git` commands in bash. This will likely become the default behavior once added.
- **Better code review behavior** - Support inline comments on specific lines and provide higher-quality reviews with more actionable feedback.
- ~**Support triggering @claude from bot users** - Allow automation and bot accounts to invoke Claude.~
- **Customizable base prompts** - Give users full control over Claude's initial context through template variables such as `$PR_COMMENTS` and `$PR_FILES`. Users can replace our default prompt entirely while still accessing key contextual data.
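
To illustrate the `workflow_dispatch` and `repository_dispatch` item, here is a minimal sketch of how another service could build the GitHub REST API requests that fire these events. It shows only the caller's side and assumes the target workflow declares the matching trigger under `on:`. The helper functions, the repository `example-org/example-repo`, the workflow file `claude.yml`, the event type `run-claude`, and the `prompt` field are all hypothetical; how the action will read such payloads is not specified in this roadmap.

```python
import json
import urllib.request

API_ROOT = "https://api.github.com"


def _build_post(path: str, token: str, body: dict) -> urllib.request.Request:
    """Hypothetical helper: build (but do not send) an authenticated JSON POST."""
    return urllib.request.Request(
        f"{API_ROOT}{path}",
        data=json.dumps(body).encode("utf-8"),
        headers={
            "Accept": "application/vnd.github+json",
            "Authorization": f"Bearer {token}",
            "Content-Type": "application/json",
        },
        method="POST",
    )


def workflow_dispatch(repo: str, workflow: str, ref: str, inputs: dict, token: str):
    """Hypothetical helper: target one workflow on a given branch or tag."""
    path = f"/repos/{repo}/actions/workflows/{workflow}/dispatches"
    return _build_post(path, token, {"ref": ref, "inputs": inputs})


def repository_dispatch(repo: str, event_type: str, payload: dict, token: str):
    """Hypothetical helper: send a custom event to the whole repository."""
    body = {"event_type": event_type, "client_payload": payload}
    return _build_post(f"/repos/{repo}/dispatches", token, body)


# Assumption: the repo, workflow file, event type, and "prompt" key are placeholders.
wf_request = workflow_dispatch(
    "example-org/example-repo", "claude.yml", "main",
    {"prompt": "Fix the failing tests"}, token="YOUR_TOKEN",
)
repo_request = repository_dispatch(
    "example-org/example-repo", "run-claude",
    {"prompt": "Triage new issues"}, token="YOUR_TOKEN",
)
# Sending either request is a call to urllib.request.urlopen(request).
```

The two events differ in scope: `workflow_dispatch` names one workflow and a ref, while `repository_dispatch` sends an `event_type` that any listening workflow in the repository can match.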
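
To make the customizable base prompts item concrete, here is a minimal sketch of how template variables could be expanded, assuming plain `$NAME` substitution via Python's `string.Template`. Only `$PR_COMMENTS` and `$PR_FILES` come from the roadmap; the `render_prompt` function, the sample values, and the newline-separated format are hypothetical, and the shipped feature may work differently.

```python
from string import Template


def render_prompt(template: str, context: dict) -> str:
    """Hypothetical helper: expand $NAME variables in a user-supplied prompt."""
    # safe_substitute leaves unknown variables as-is instead of raising KeyError.
    return Template(template).safe_substitute(context)


# A user-written prompt that replaces the default one entirely.
custom_prompt = "Review these files:\n$PR_FILES\n\nDiscussion so far:\n$PR_COMMENTS"

# Assumption: each variable is a newline-separated string; the values are made up.
context = {
    "PR_FILES": "\n".join(["src/app.py", "README.md"]),
    "PR_COMMENTS": "Please add a test for the empty-input case.",
}

prompt = render_prompt(custom_prompt, context)
print(prompt)
```

Substitution here runs in a single pass, so a PR comment that happens to contain the text `$PR_FILES` is inserted literally rather than expanded again.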

---

**Note:** This roadmap represents our current vision for reaching `v1.0` and is subject to change based on user feedback and development priorities.

We welcome feedback on these planned features! If you'd like to contribute to any of them, please open an issue to discuss implementation details with us. We're also open to suggestions for features not listed here.
