# Security Policy

Thank you for helping us keep this action and the systems it interacts with secure.

## Reporting Security Issues

This repository is maintained by [Anthropic](https://www.anthropic.com/).

The security of our systems and user data is Anthropic’s top priority. We appreciate the work of security researchers who act in good faith to identify and report potential vulnerabilities.

Our security program is managed on HackerOne. Please report any validated vulnerability in this action through the HackerOne [submission form](https://hackerone.com/4f1f16ba-10d3-4d09-9ecc-c721aad90f24/embedded_submissions/new).

## Anthropic Bug Bounty

Our Bug Bounty Program Guidelines are defined on our [HackerOne program page](https://hackerone.com/anthropic).
